# Contributing Guidelines

Thank you for your interest in contributing to our project. We greatly value feedback and contributions from our
community, whether they take the form of a bug report, new feature, correction, or additional documentation.

Please read through this document before submitting any issues or pull requests to ensure we have all the necessary
information to effectively respond to your bug report or contribution.


## Reporting Bugs/Feature Requests

We welcome you to use the GitHub issue tracker to report bugs or suggest features.

Before filing an issue, please check existing open and recently closed issues to make sure nobody else has already
reported it. Please include as much information as you can. Details like these are incredibly useful:

* A reproducible test case or series of steps
* The version of our code being used
* Any modifications you've made relevant to the bug
* Anything unusual about your environment or deployment
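
Some of these details can be collected automatically. The following is a minimal sketch, assuming you work from a git
clone with Python 3 installed; the helpers `git_output` and `issue_details` are hypothetical and not part of this
project. It covers the code version, local modifications, and basic environment information.

```python
import platform
import subprocess


def git_output(*args):
    """Hypothetical helper: return git's output, or "unavailable" if git fails."""
    try:
        result = subprocess.run(
            ["git", *args], capture_output=True, text=True, check=True
        )
    except (OSError, subprocess.CalledProcessError):
        # git is not installed, or the command failed (e.g. not a git clone).
        return "unavailable"
    return result.stdout.strip()


def issue_details():
    """Hypothetical helper: build a Markdown list to paste into an issue."""
    # Assumption: the current commit hash identifies the code version.
    version = git_output("rev-parse", "--short", "HEAD")
    # One entry per modified or untracked path, joined onto a single line.
    status = git_output("status", "--short")
    changes = ", ".join(line.strip() for line in status.splitlines()) or "none"
    return "\n".join([
        f"* Code version: {version}",
        f"* Local modifications: {changes}",
        f"* Python: {platform.python_version()}",
        f"* Platform: {platform.platform()}",
    ])


if __name__ == "__main__":
    print(issue_details())
```

The reproduction steps still need to be written by hand, and it is worth reviewing the output for sensitive file names
before posting it publicly.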


## Contributing via Pull Requests
Contributions via pull requests are much appreciated. Before sending us a pull request, please ensure that:

1. You are working against the latest source on the *main* branch.
2. You have checked existing open and recently merged pull requests to make sure nobody else has already addressed the problem.
3. You have opened an issue to discuss any significant work; we would hate for your time to be wasted.

To send us a pull request, please:

1. Fork the repository.
2. Modify the source, focusing on the specific change you are contributing. If you also reformat all the code, it will be hard for us to review your change.
3. Ensure local tests pass.
4. Commit to your fork using clear commit messages.
5. Send us a pull request, answering any default questions in the pull request interface.
6. Pay attention to any automated CI failures reported in the pull request, and stay involved in the conversation.
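
The git side of these steps can be sketched as follows. This assumes your fork is cloned as the `origin` remote and this
repository is added as a remote named `upstream`; the helper functions, branch name, file name, and commit message are
hypothetical. By default the sketch only prints the commands (Python 3.8 or later).

```python
import shlex
import subprocess


def start_commands(branch):
    """Hypothetical helper: branch off the latest upstream *main*."""
    # Assumption: "upstream" is the remote that points at this repository.
    return [
        ["git", "fetch", "upstream"],
        ["git", "checkout", "-b", branch, "upstream/main"],
    ]


def publish_commands(branch, files, message):
    """Hypothetical helper: commit only the listed files and push to your fork."""
    # Assumption: "origin" is the remote that points at your fork.
    return [
        ["git", "add", "--", *files],
        ["git", "commit", "-m", message],
        ["git", "push", "-u", "origin", branch],
    ]


def run_all(commands, dry_run=True):
    """Print each command, and execute it only when dry_run is False."""
    for command in commands:
        print(shlex.join(command))
        if not dry_run:
            subprocess.run(command, check=True)  # stop at the first failure


if __name__ == "__main__":
    # Hypothetical branch, file, and message, for illustration only.
    run_all(start_commands("fix-typo"))
    # Modify the source and run the local tests between these two calls.
    run_all(publish_commands("fix-typo", ["README.md"], "Fix typo in README"))
```

Staging files by name, rather than adding the whole working tree, helps keep the commit limited to the change you are
contributing.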

GitHub provides additional documentation on [forking a repository](https://help.github.com/articles/fork-a-repo/) and
[creating a pull request](https://help.github.com/articles/creating-a-pull-request/).


## Finding Contributions to Work On
Looking at the existing issues is a great way to find something to work on. Our projects use the default GitHub issue labels (enhancement/bug/duplicate/help wanted/invalid/question/wontfix), so any 'help wanted' issues are a good place to start.
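
One way to list these issues is to filter the issue tracker by label. This small sketch builds such a link using GitHub's
`is:` and `label:` search qualifiers; `label_search_url` is a hypothetical helper, and `OWNER` and `REPO` are
placeholders for the actual repository.

```python
from urllib.parse import urlencode


def label_search_url(owner, repo, label):
    """Hypothetical helper: link to the open issues that carry the given label."""
    # Quoting the label keeps multi-word names such as "help wanted" together.
    query = f'is:issue is:open label:"{label}"'
    return f"https://github.com/{owner}/{repo}/issues?{urlencode({'q': query})}"


if __name__ == "__main__":
    # OWNER and REPO are placeholders; substitute the real values.
    print(label_search_url("OWNER", "REPO", "help wanted"))
```

The same query, `is:issue is:open label:"help wanted"`, can also be typed directly into the issue tracker's search box.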


## Code of Conduct
This project has adopted the [Amazon Open Source Code of Conduct](https://aws.github.io/code-of-conduct).
For more information, see the [Code of Conduct FAQ](https://aws.github.io/code-of-conduct-faq) or contact
opensource-codeofconduct@amazon.com with any additional questions or comments.


## Security Issue Notifications
If you discover a potential security issue in this project, we ask that you notify AWS/Amazon Security via our [vulnerability reporting page](http://aws.amazon.com/security/vulnerability-reporting/). Please do **not** create a public GitHub issue.


## Licensing

See the [LICENSE](LICENSE) file for our project's licensing. We will ask you to confirm the licensing of your contribution.
