# Welcome to Anthropic's Prompt Engineering Interactive Tutorial - Bedrock Edition

## Course introduction and goals

This course gives you a comprehensive, step-by-step understanding of how to engineer optimal prompts for Claude using Amazon Bedrock.

**After completing this course, you will be able to**:
- Apply the basic structure of a good prompt
- Recognize common failure modes and address them with '80/20' techniques (the few fixes that resolve most problems)
- Understand Claude's strengths and weaknesses
- Build strong prompts from scratch for common use cases

## Course structure and content

This course gives you many chances to practice writing and troubleshooting prompts yourself. It is divided into **9 chapters with accompanying exercises**, plus an appendix of more advanced methods. You should **work through the course in chapter order**.

**Each lesson has an "Example Playground" area** at the bottom where you can experiment with the lesson's examples and see for yourself how changing a prompt changes Claude's response. There is also an [answer key](https://docs.google.com/spreadsheets/d/1jIxjzUWG-6xBVIa2ay6yDpLyeuOh_hR_ZB75a47KX_E/edit?usp=sharing). Although the answer key is structured for first-party (1P) Anthropic API requests, the same solutions apply on Bedrock.
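
To see why the answer key carries over, here is a minimal sketch that builds the same request for both APIs. The prompt content stays identical and only the wrapper around it changes. The helper `build_requests` is hypothetical, and the model IDs, the `anthropic_version` value, and the `max_tokens` default are assumptions you should check against the current Anthropic and AWS documentation.

```python
import json

# Assumed identifiers: verify against the current Anthropic and AWS docs.
FIRST_PARTY_MODEL = "claude-3-haiku-20240307"
BEDROCK_MODEL_ID = "anthropic.claude-3-haiku-20240307-v1:0"
BEDROCK_VERSION = "bedrock-2023-05-31"


def build_requests(prompt, system="", max_tokens=2000):
    """Hypothetical helper: return (first-party, Bedrock) request arguments."""
    # The fields you engineer (messages, system prompt) are shared by both APIs.
    shared = {
        "max_tokens": max_tokens,
        "messages": [{"role": "user", "content": prompt}],
    }
    if system:
        shared["system"] = system

    # First-party: the model name sits alongside the other fields.
    first_party = {"model": FIRST_PARTY_MODEL, **shared}

    # Bedrock: the model ID is passed separately and the body is a JSON string.
    bedrock = {
        "modelId": BEDROCK_MODEL_ID,
        "body": json.dumps({"anthropic_version": BEDROCK_VERSION, **shared}),
    }
    return first_party, bedrock


first_party, bedrock = build_requests("Hi Claude, how are you?")
print(json.loads(bedrock["body"])["messages"] == first_party["messages"])  # True
```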

Note: This tutorial uses Claude 3 Haiku, the smallest, fastest, and cheapest model in the Claude 3 family. Anthropic has [two other models](https://docs.anthropic.com/claude/docs/models-overview) in this family, Claude 3 Sonnet and Claude 3 Opus. Both are more intelligent than Haiku, and Opus is the most intelligent of the three.
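
If you want to compare how these models respond to the same prompt, switching is typically a matter of changing the model ID. This is a minimal sketch, assuming `client` is a boto3 `bedrock-runtime` client and that your AWS account has access to these models in your region. The helper `ask_claude` and the short names in `MODEL_IDS` are hypothetical, and the model IDs and `anthropic_version` value are assumptions to verify against the AWS documentation.

```python
import json

# Assumed Bedrock model IDs: availability varies by region and account.
MODEL_IDS = {
    "haiku": "anthropic.claude-3-haiku-20240307-v1:0",
    "sonnet": "anthropic.claude-3-sonnet-20240229-v1:0",
    "opus": "anthropic.claude-3-opus-20240229-v1:0",
}


def ask_claude(client, prompt, model="haiku", max_tokens=2000):
    """Hypothetical helper: send one user message and return the reply text."""
    body = json.dumps({
        "anthropic_version": "bedrock-2023-05-31",  # assumed version string
        "max_tokens": max_tokens,
        "messages": [{"role": "user", "content": prompt}],
    })
    response = client.invoke_model(modelId=MODEL_IDS[model], body=body)
    # The response body is a stream of JSON; return the first content block's text.
    payload = json.loads(response["body"].read())
    return payload["content"][0]["text"]
```

For example, create a client with `boto3.client("bedrock-runtime")`, then call `ask_claude(client, "Hi Claude, how are you?")` for Haiku, or pass `model="opus"` to try the same prompt on Opus.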

When you are ready to begin, go to `01_Basic Prompt Structure`.

## Table of Contents

Each chapter consists of a lesson and a set of exercises.

### Beginner
- **Chapter 1:** Basic Prompt Structure

- **Chapter 2:** Being Clear and Direct

- **Chapter 3:** Assigning Roles

### Intermediate
- **Chapter 4:** Separating Data from Instructions

- **Chapter 5:** Formatting Output & Speaking for Claude

- **Chapter 6:** Precognition (Thinking Step by Step)

- **Chapter 7:** Using Examples

### Advanced
- **Chapter 8:** Avoiding Hallucinations

- **Chapter 9:** Building Complex Prompts (Industry Use Cases)
  - Complex Prompts from Scratch - Chatbot
  - Complex Prompts for Legal Services
  - **Exercise:** Complex Prompts for Financial Services
  - **Exercise:** Complex Prompts for Coding
  - Congratulations & Next Steps

- **Appendix:** Beyond Standard Prompting
  - Chaining Prompts
  - Tool Use
  - Empirical Performance Evaluations
  - Search & Retrieval